# Slack × Claude Managed Agents has moved

This example now lives in the Claude Quickstarts repo:

**[claude-quickstarts/managed-agents/slack](https://github.com/anthropics/claude-quickstarts/tree/main/managed-agents/slack)**

It is a runnable app rather than a notebook, and runnable apps belong in [claude-quickstarts](https://github.com/anthropics/claude-quickstarts). This repo keeps the notebook demos, including [`slack_data_bot.ipynb`](../slack_data_bot.ipynb).

## If you set up the old version

The app behaves the same as before, but three setup details changed in the move:

- The agent and environment are now defined in `agents/slack-assistant/*.yaml` and created with `./agents/setup.sh` and the [`ant` CLI](https://platform.claude.com/docs/en/cli-sdks-libraries/cli/quickstart). `bun run setup` has been removed.
- The Anthropic webhook route is `/managed-agents/webhook`, not `/cma-webhook`. Update the endpoint URL in Claude Console → Manage → Webhooks.
- Configuration is read from `.env`, not `.env.local`.
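
The webhook and configuration changes above can be scripted. Here is a minimal sketch, assuming the variable names in your `.env.local` are still the ones the new app expects (check them against the new README). The helpers `migrate_env` and `new_webhook_url` are hypothetical, and `example.com` is a placeholder for your own host.

```shell
# Hypothetical helper: copy the old .env.local to the new app's .env.
# Assumption: the variable names did not change in the move.
migrate_env() {
  old_dir="$1"
  new_dir="$2"
  # Refuse to overwrite a .env that already exists.
  if [ -e "$new_dir/.env" ]; then
    echo "$new_dir/.env already exists; merge it by hand" >&2
    return 1
  fi
  cp "$old_dir/.env.local" "$new_dir/.env"
}

# Hypothetical helper: swap the old route suffix for the new one.
# Assumption: the old URL ends in /cma-webhook, with no trailing slash or query string.
new_webhook_url() {
  printf '%s\n' "${1%/cma-webhook}/managed-agents/webhook"
}

# example.com is a placeholder host.
new_webhook_url "https://example.com/cma-webhook"
# prints https://example.com/managed-agents/webhook
```

Call `migrate_env` with the old app directory first and the new one second. `new_webhook_url` only prints the URL, so you still need to paste it into Claude Console yourself.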

The last version of the code that lived here is at [`a97b9a2`](https://github.com/anthropics/claude-cookbooks/tree/a97b9a2dc300635f0c26b5e05d0b54bbe0279ee5/managed_agents/slack).
